# IP Counsel Plugin

Intellectual property practice: trademark, copyright, patent, trade secret, and open source. Drafts and triages cease-and-desist letters and DMCA takedowns (sending and responding), runs first-pass trademark clearance and freedom-to-operate (FTO) triage, screens invention disclosures, reviews IP clauses in agreements, tracks registrations and renewal deadlines, and checks open source license compliance. Built around a practice profile written by a cold-start interview, so the plugin works from *your* enforcement posture, portfolio, and approval matrix rather than generic ones.

**Every output is a draft for attorney review (cited, flagged, and gated), not a legal conclusion.** The plugin does the work: it reads the documents, applies your playbook, finds the issues, and drafts the memo. A lawyer reviews, verifies, and decides. Citations are tagged by source so you know which ones came from a research tool and which ones need checking. Privilege markers are applied conservatively so that privilege is not waived by accident. Consequential actions (filing, sending, executing) are gated behind explicit confirmation.

## Who this is for

| Role | Primary workflows |
|---|---|
| **In-house IP counsel** | Enforcement decisions, clause review, portfolio oversight, FTO triage |
| **IP paralegal / specialist** | Portfolio and renewal tracking, clearance first passes, matter intake |
| **Brand protection manager** | Cease-and-desists, DMCA takedowns, watch-service follow-up |
| **IP prosecutor (TM / copyright)** | Clearance, clause review, portfolio maintenance — *not patent claim drafting* |
| **Law firm IP associate** | Matter workspaces per client, clearance and FTO triage, clause review |
| **Legal ops managing an IP portfolio** | Registration tracker, renewal deadlines, OSS compliance checks |

This plugin does **not** draft patent claims. Patent prosecution with claim strategy is a specialist craft that needs a patent agent or patent attorney and should not be outsourced to a generalist tool. Patent work here is limited to FTO triage (is this product blocked by someone else's patent?), first-pass screening of invention disclosures, IP clause review in agreements, portfolio renewal tracking, and infringement triage.

## First run: the cold-start interview

On first use, the plugin interviews you (ten to fifteen minutes, conversational) to learn how your practice actually works. It asks about your practice area mix, jurisdiction footprint, enforcement posture, approval matrix, and escalation triggers. Then it asks for whatever you have of your portfolio list, brand guidelines, C&D templates, enforcement playbook, and OSS policy, so it can extract the details rather than make you retype them.

It writes what it learns to `~/.claude/plugins/config/claude-for-legal/ip-legal/CLAUDE.md` — a plain-English document about your practice that every other skill reads before doing anything. You edit the document, not a config file.

```
/ip-legal:cold-start-interview
```

**Practice area mix.** Early in setup, you'll be asked which IP areas you actually work in — trademark, patent, copyright, trade secret, open source, or all. The plugin skips questions in areas you don't practice. Your configuration can hold multiple areas in parallel, and each skill asks which area applies when it's not obvious from what you paste.
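
A minimal sketch of that skip behavior, for illustration only. The area names come from the setup question; the function names, the `(area, text)` question format, and the sample questions are the example's own, not the plugin's actual logic.

```python
PRACTICE_AREAS = {"trademark", "patent", "copyright", "trade secret", "open source"}


# Hypothetical helpers below; they are not part of the plugin.
def expand_areas(selected):
    """Turn interview answers into a set of areas; "all" selects every area."""
    return set(PRACTICE_AREAS) if "all" in selected else set(selected) & PRACTICE_AREAS


def questions_to_ask(questions, areas):
    """Keep general questions (area is None) and questions for practiced areas."""
    return [text for area, text in questions if area is None or area in areas]


# Hypothetical sample questions.
QUESTIONS = [
    (None, "Which jurisdictions do you cover?"),
    ("patent", "Who handles FTO review?"),
    ("trademark", "Do you use a watch service?"),
]
areas = expand_areas(["trademark", "copyright"])
print(questions_to_ask(QUESTIONS, areas))  # the patent question is skipped
```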

**Enforcement posture.** You'll be asked where you land on the aggressive / measured / conservative spectrum for sending assertion letters, and who approves sending each letter type. The posture you choose sets the defaults for the cease-and-desist, takedown, and infringement-triage skills.
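
One way to picture how a posture and an approval matrix combine, as a rough sketch. The posture names appear in this README, and the mapping follows the posture definitions in the plugin's `CLAUDE.md` template; the approver titles and the function name are the example's own, and your practice profile holds the real values.

```python
# This mapping follows the posture definitions in the CLAUDE.md template.
HOLD = "assert only when filing is probable and business has signed off"
DEFAULT_RESPONSE = {
    "aggressive": "C&D",
    "measured": "soft letter",
    "conservative": HOLD,
}


def starting_point(posture, approval_matrix):
    """Hypothetical helper: return (default response, required approver)."""
    response = DEFAULT_RESPONSE[posture]
    if response == HOLD:
        return response, None  # no letter type is chosen yet, so no approver is looked up
    # A letter type with no approver on file raises KeyError instead of guessing.
    return response, approval_matrix[response]


# Hypothetical approval matrix: letter type -> who approves sending it.
matrix = {"soft letter": "IP counsel", "C&D": "General counsel"}
print(starting_point("measured", matrix))
```

The result is only a starting default; the attorney still decides what, if anything, goes out.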

## Commands

| Command | What it does |
|---|---|
| `/ip-legal:cold-start-interview` | Run (or re-run) the cold-start interview |
| `/ip-legal:cease-desist [context]` | Cease-and-desist: draft an outbound letter or triage an inbound one, with the approval routing your CLAUDE.md requires |
| `/ip-legal:takedown [context]` | DMCA takedown — send, respond to a received notice, or draft a counter-notice |
| `/ip-legal:clearance [mark]` | First-pass trademark clearance: knockout search + confusion analysis; an attorney still signs off |
| `/ip-legal:fto-triage [product / claim scope]` | Freedom-to-operate triage — surfaces blocking references for attorney review |
| `/ip-legal:invention-intake [disclosure]` | Invention disclosure first-pass screen — novelty, obviousness, §101, bar dates, detectability, strategic value |
| `/ip-legal:infringement-triage [context]` | Infringement triage: is this worth pursuing, and how? |
| `/ip-legal:ip-clause-review [file]` | Review IP clauses in an agreement — assignment, license grant, IP indemnity, OSS reps |
| `/ip-legal:oss-review [repo / file list]` | Open source license compliance check — copyleft obligations, attribution, license compatibility |
| `/ip-legal:portfolio` | Registration and renewal tracker — what's due, what's filed, what needs action |
| `/ip-legal:matter-workspace` | Manage matter workspaces (multi-client private practice only) — new, list, switch, close, none |

## Skills

| Skill | Purpose |
|---|---|
| **cold-start-interview** | First-run interview that writes `~/.claude/plugins/config/claude-for-legal/ip-legal/CLAUDE.md` |
| **cease-desist** | Draft or triage a C&D; routes through the approval matrix before sending |
| **takedown** | DMCA notice, response to a received takedown, or counter-notice |
| **clearance** | Knockout search + likelihood-of-confusion first pass for a proposed mark |
| **fto-triage** | FTO triage — flags references an attorney should read before launch |
| **invention-intake** | First-pass patentability screen for an invention disclosure — novelty, obviousness, §101, bar dates, detectability, strategic value |
| **infringement-triage** | Given an apparent infringement, decide: ignore / soft letter / C&D / file |
| **ip-clause-review** | Reviews IP clauses in MSAs, SOWs, licenses, contractor agreements |
| **oss-review** | Checks open source licenses in a repo against the OSS policy |
| **portfolio** | Register of registrations, renewal deadlines, status dashboard |
| **matter-workspace** | Create, list, switch, and close matter workspaces for multi-client practices; isolates each client/matter so context does not leak across them |

## Interactive commands vs. scheduled agents

The commands above run when you invoke them, while you're working a matter. The agent below runs on a schedule, to catch what moves while you're not looking:

| Agent | What it watches | Default cadence |
|---|---|---|
| **ip-renewal-watcher** | Portfolio register — computes what's due (renewals, affidavits, maintenance) in the next 90 days and posts a ranked deadline report | Weekly |
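
The watcher's 90-day report can be sketched as a filter and a sort. This is a minimal illustration, assuming each register entry already carries a computed due date and that "ranked" means soonest first; the `Deadline` fields, the `upcoming` function, and the sample entries are hypothetical.

```python
from dataclasses import dataclass
from datetime import date, timedelta


@dataclass(frozen=True)
class Deadline:
    """Hypothetical register entry."""
    asset: str
    kind: str  # "renewal", "affidavit", or "maintenance"
    due: date


def upcoming(register, today, window_days=90):
    """Return deadlines due within the window, soonest first (assumed ranking)."""
    cutoff = today + timedelta(days=window_days)
    # No lower bound: overdue entries are kept and sort to the top.
    return sorted((d for d in register if d.due <= cutoff), key=lambda d: d.due)


# Hypothetical sample data.
register = [
    Deadline("TM-001", "renewal", date(2025, 3, 1)),
    Deadline("PAT-002", "maintenance", date(2025, 1, 20)),
    Deadline("TM-003", "affidavit", date(2025, 9, 1)),  # outside the window
]
for d in upcoming(register, today=date(2025, 1, 6)):
    print(d.due, d.asset, d.kind)
```

Keeping overdue entries is a choice made for this sketch: a missed deadline should stay visible rather than drop off the report.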

## Connectors and citation verification

**Connect a research tool first — the citation guardrails depend on it.** Without one, every cite is tagged `[verify]` and the reviewer note above each deliverable records that sources weren't verified. The plugin works either way; it just does more of the verification for you when a research tool is connected.

The legal research connectors determine whether a citation arrives traceable to a source or has to be checked by hand. A citation retrieved through **CourtListener** (U.S. court opinions, PACER dockets, citation verification) or **Descrybe** (primary-law search, citation treatment, quoted-language verification) is tagged with its source and can be traced back. A citation from the model's knowledge or from web search is tagged `[verify]` or `[verify-pinpoint]` and should be checked against a primary source before anyone relies on it. The plugin tiers its citations so your verification time goes where it matters.
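
The tiering rule can be sketched in a few lines. The tool names and the `[verify]` / `[verify-pinpoint]` tags are from this README; the source-tag format (such as `[CourtListener]`) and the use of `[verify-pinpoint]` for pinpoint citations follow the skill files of other plugins in this repository, and the function names are hypothetical.

```python
RESEARCH_TOOLS = {"CourtListener", "Descrybe"}


def tag_citation(source, has_pinpoint=False):
    """Hypothetical helper: pick a tag based on where a citation came from."""
    if source in RESEARCH_TOOLS:
        return f"[{source}]"  # source-tagged citation, e.g. [CourtListener]
    # Model knowledge or web search: flag it for a primary-source check.
    # The pinpoint tag is for pinpoint cites (subsection letters, volume/page numbers, paragraph numbers).
    return "[verify-pinpoint]" if has_pinpoint else "[verify]"


def needs_check(tag):
    """True for either of the two verify tags."""
    return tag.startswith("[verify")


print(tag_citation("CourtListener"), tag_citation("web search", has_pinpoint=True))
```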

## Integrations

Ships with connectors configured in `.mcp.json`:

- **Solve Intelligence** — patent and non-patent literature search, SEP technical standards, prior art, claim analysis
- **CourtListener** — U.S. court opinions, PACER dockets, citation verification
- **Descrybe** — primary law research by concept or wording, citation treatment, quoted-language verification
- **Slack** — search messages, read channels, find discussions
- **Google Drive** — search, read, and fetch documents

With patent research connected: FTO and prior-art skills pull references automatically instead of relying on user-supplied lists.

With a case-law tool connected: clearance and infringement-triage skills verify precedent and check whether a cited case is still good law.

With Drive or Slack connected: portfolio exports, C&D templates, and enforcement-log updates route through the channel you designate.
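
The connector-to-behavior relationship amounts to a small lookup, sketched here for illustration. It assumes Solve Intelligence counts as "patent research" and that CourtListener and Descrybe both count as "case-law tools"; the capability labels and the function name are hypothetical.

```python
# Assumed grouping: any one connector in a group unlocks that behavior.
CAPABILITIES = {
    "automatic patent references": {"Solve Intelligence"},
    "precedent verification": {"CourtListener", "Descrybe"},
    "document and channel routing": {"Google Drive", "Slack"},
}


def unlocked(connected):
    """Hypothetical helper: list the behaviors the connected tools enable."""
    connected = set(connected)
    return [name for name, tools in CAPABILITIES.items() if tools & connected]


print(unlocked(["CourtListener", "Slack"]))
```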

## Quick start

### 1. Get interviewed

```
/ip-legal:cold-start-interview
```

Ten to fifteen minutes. Have your portfolio list, brand guidelines (if any), a C&D template (if any), and your OSS policy (if any) ready to share.

Your configuration is stored at `~/.claude/plugins/config/claude-for-legal/ip-legal/CLAUDE.md` and survives plugin updates.

### 2. Clear a mark

```
/ip-legal:clearance "APEXLEAF"
```

Output: knockout-hit list, likelihood-of-confusion factor analysis, flags for attorney review. Not a go/no-go.

### 3. See what's due

```
/ip-legal:portfolio
```

Output: registrations with renewal, affidavit, or maintenance deadlines in the next 90 days, grouped by urgency.
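
As a rough sketch of what "grouped by urgency" could mean: the 90-day horizon comes from this README, while the 30- and 60-day thresholds and the group labels come from the report format of the `ip-renewal-watcher` agent, which also lists in grace / lapsed, agent-managed, and unknown items that this sketch leaves out. The function name and the sample entries are the example's own.

```python
from datetime import date

# Thresholds (days left) and labels from the ip-renewal-watcher report format.
BUCKETS = [(30, "DUE WITHIN 30 DAYS"), (60, "DUE 30-60 DAYS"), (90, "DUE 60-90 DAYS")]


def group_by_urgency(deadlines, today):
    """Hypothetical helper: map each label to the names that fall in its bucket."""
    groups = {label: [] for _, label in BUCKETS}
    for name, due in sorted(deadlines.items(), key=lambda item: item[1]):
        days_left = (due - today).days
        for limit, label in BUCKETS:
            if 0 <= days_left <= limit:
                groups[label].append(name)
                break  # first (tightest) bucket wins; past due or beyond 90 days is omitted
    return groups


# Hypothetical sample data.
deadlines = {
    "TM-A renewal": date(2025, 1, 15),
    "TM-B affidavit": date(2025, 2, 20),
    "PAT-C maintenance": date(2025, 3, 25),
    "TM-D renewal": date(2025, 12, 1),
}
print(group_by_urgency(deadlines, today=date(2025, 1, 1)))
```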

## File structure

```
ip-legal/
├── .claude-plugin/plugin.json
├── .mcp.json
├── CLAUDE.md                    # Your practice profile — written by cold-start, edited by you
├── README.md
├── agents/
│   └── ip-renewal-watcher.md
├── skills/
│   ├── cold-start-interview/
│   ├── cease-desist/
│   ├── takedown/
│   ├── clearance/
│   ├── fto-triage/
│   ├── invention-intake/
│   ├── infringement-triage/
│   ├── ip-clause-review/
│   ├── oss-review/
│   ├── portfolio/
│   └── matter-workspace/
└── hooks/hooks.json
```

## Configuration

The plugin reads user-specific configuration from:

```
~/.claude/plugins/config/claude-for-legal/ip-legal/CLAUDE.md
```

This path survives plugin updates. The `CLAUDE.md` that ships with the plugin is a template and is replaced on every upgrade, so edits made there are lost. The cold-start interview writes your populated version to the config path above; from then on, edit that file directly when something changes.
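
To confirm you are editing the persistent copy rather than the template, a small check like this may help. The path is the documented one; the helper names and messages are hypothetical and not part of the plugin.

```python
from pathlib import Path

# Documented location of the populated profile, relative to the home directory.
PROFILE = Path(".claude/plugins/config/claude-for-legal/ip-legal/CLAUDE.md")


def profile_path(home=None):
    """Hypothetical helper: path of the profile that survives plugin updates."""
    return Path(home or Path.home()) / PROFILE


def profile_hint(home=None):
    """Say which step comes next, based on whether the profile exists yet."""
    path = profile_path(home)
    if path.is_file():
        return f"Edit {path}"
    return "Run /ip-legal:cold-start-interview first"


print(profile_hint())
```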

## How it learns

Your practice profile at `~/.claude/plugins/config/claude-for-legal/ip-legal/CLAUDE.md` isn't static; it improves as you use the plugin. Skills tell you when an output used a default you should tune. The `ip-renewal-watcher` agent tracks the portfolio register and surfaces upcoming renewal deadlines at your cadence (weekly by default). To update the profile, re-run setup, edit the file directly, or tell a skill to record a new position.

## Notes

- Every skill reads the practice profile first. If it finds placeholders, it stops and tells you to run `/ip-legal:cold-start-interview`. There's no generic fallback — a generic IP posture is worse than no posture.
- Sending a C&D starts a fight. The `/ip-legal:cease-desist` skill will not send anything itself; it drafts, surfaces the approval matrix entry, and waits for the approver.
- `/ip-legal:clearance` and `/ip-legal:fto-triage` are **first-pass** triage. The output is a research package for an attorney, not a clearance opinion. Each skill says so on every run.
- `/ip-legal:oss-review` flags license obligations and incompatibilities. It does not bless a commercial-use decision — engineering and legal decide that together.
- Patent claim drafting is intentionally out of scope. This plugin plays well alongside a patent prosecution specialist; it does not replace one.
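
The two gates in these notes (stop on an unfinished profile, and draft without sending) can be sketched together. The `[PLACEHOLDER]` marker is the one the plugin's template uses for unfilled fields; the exception, the function names, and the returned fields are the example's own.

```python
PLACEHOLDER = "[PLACEHOLDER"  # matches "[PLACEHOLDER]" and "[PLACEHOLDER — ...]" in the template


class SetupRequired(RuntimeError):
    """Hypothetical error: the practice profile has not been completed."""


def require_profile(profile_text):
    """Gate 1: stop on placeholders instead of falling back to generic defaults."""
    if PLACEHOLDER in profile_text:
        raise SetupRequired("Run /ip-legal:cold-start-interview first.")


def prepare_cease_desist(profile_text, draft, approver):
    """Gate 2: hand the draft to the approver; there is no send step here."""
    require_profile(profile_text)
    return {"draft": draft, "approver": approver, "status": "awaiting approval"}


# Hypothetical profile text, draft, and approver.
result = prepare_cease_desist("Posture: measured", "Draft letter text", "IP counsel")
print(result["status"])
```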
